# Translation Rulebook — [source language] → [target language]

> **The meta-rule: if two agents could answer a question differently, the
> answer goes in this file.** This document is read by every implementer,
> reviewer, and fixer before they touch code. It is read-only inside any loop —
> amendments are queued for the human and applied between batches.
>
> For a filled-in example at production scale, see Bun's
> [PORTING.md](https://github.com/oven-sh/bun/commit/46d3bc29f270fa881dd5730ef1549e88407701a5)
> (576 lines, Zig→Rust) — the shape below is that document, generalized.

Read this whole document before writing any code.

## 0. Scope and posture

- This is a **structure-preserving** migration: same architecture, same data
  structures, same file boundaries unless a rule below says otherwise. You are
  translating, not improving. <!-- If redesigning, replace this section with
  your ARCHITECTURE.md and delete the bakeoff from your Step 2. -->
- Drafts do not need to compile. **Do not run the compiler** — it grades
  everything in Step 4.
  <!-- Cheap typechecker (tsc, go vet)? Replace this bullet with the cheap-referee variant — see README Step 4 and examples/run1-toml/RULEBOOK.md §0. -->
- The first pass optimizes for **correct translation**, not performance.
  Translations known to be slow but faithful are fine: mark them `PERF(port):`
  with one line on what the fast version would be, and move on.
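
A minimal sketch of a slow-but-faithful translation, assuming Rust as the
target and a source routine that finds a key by linear scan. `lookup` and its
data shape are hypothetical.

```rust
/// Hypothetical port of a source routine that scans entries in order.
pub fn lookup(entries: &[(String, i64)], key: &str) -> Option<i64> {
    // PERF(port): index entries in a HashMap that keeps the first value per key.
    for (name, value) in entries {
        // The first match wins, as in the assumed source loop.
        if name == key {
            return Some(*value);
        }
    }
    None
}
```

The scan preserves first-match behavior on duplicate keys. A plain
`HashMap::insert` loop would keep the last value instead, which is the kind of
silent change an early optimization can introduce.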

## 1. Ecosystem adoption — what we use and what we ban

The target ecosystem will offer idiomatic alternatives for everything. Decide
once, here, which are adopted and which are banned — or every agent decides
differently and the codebase becomes a museum of styles.

| Area | Decision | Why |
|---|---|---|
| Async model | [e.g., BANNED: no async runtime; keep the source's threading model] | [why] |
| Standard library I/O | [e.g., use X, never Y] | [why] |
| String/bytes policy | [e.g., bytes everywhere internally, convert at boundaries] | [why] |
| Third-party deps | [default: NONE without a rule here naming the crate/package] | [why] |
| Error model | see §2 | |
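
As one illustration, the example string/bytes policy could look like this in a
Rust target. The `key=value` line format and both function names are
hypothetical.

```rust
use std::str::Utf8Error;

/// Hypothetical internal helper: works on raw bytes and never decodes them.
pub fn split_key_value(line: &[u8]) -> Option<(&[u8], &[u8])> {
    let eq = line.iter().position(|&b| b == b'=')?;
    Some((&line[..eq], &line[eq + 1..]))
}

/// Hypothetical boundary helper: the one place bytes become text.
pub fn to_text(raw: &[u8]) -> Result<&str, Utf8Error> {
    std::str::from_utf8(raw)
}
```

Input that is not valid UTF-8 passes through the internal helper untouched and
can fail only at the boundary.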

## 2. Constructs with no equivalent — one canonical mapping each

Every source construct the target lacks gets exactly one translation, listed
here. An implementer who invents a second mapping for a listed construct is
violating a rule; a reviewer who sees an unlisted construct flags it for this
table.

| Source construct | Canonical target translation | Notes / evidence |
|---|---|---|
| [e.g., error union / exceptions] | [e.g., `Result<T, E>` with this `E`] | |
| [e.g., null / optional] | [e.g., `Option<T>`, never sentinel values] | |
| [e.g., inheritance] | [e.g., trait + composition, this shape] | |
| [e.g., out-of-bounds indexing] | [source raises / returns sentinel / UB: replicate the source's behavior explicitly] | A target that silently returns `undefined` where the source raises is a defect factory |
| `isalpha()` at identifier start — **example row, C-family sources** | [decide the identifier-start and continuation sets explicitly; never reach for the target's "is alphabetic" helper unchecked] | Target helpers disagree with C's `isalpha()` on underscore and locale — Run 2: `_` accepted at identifier start gave one-byte-off error offsets |
| [add rows as the survey finds them] | | |
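
A sketch of the indexing and identifier rows once filled in, with Rust as the
assumed target. It assumes the source raises on a bad index, calls `isalpha()`
in the "C" locale, and allows digits and `_` after the first character. All
names are hypothetical.

```rust
/// Hypothetical shared error type for the port.
#[derive(Debug, PartialEq)]
pub enum PortError {
    IndexOutOfRange { index: usize, len: usize },
}

/// Assumption: the source raises on a bad index, so the port returns an error.
pub fn item_at(items: &[i64], index: usize) -> Result<i64, PortError> {
    items.get(index).copied().ok_or(PortError::IndexOutOfRange {
        index,
        len: items.len(),
    })
}

/// Matches isalpha() in the "C" locale: ASCII letters only, no underscore.
pub fn is_ident_start(b: u8) -> bool {
    matches!(b, b'A'..=b'Z' | b'a'..=b'z')
}

/// Assumption: digits and `_` are legal after the first character.
pub fn is_ident_continue(b: u8) -> bool {
    is_ident_start(b) || matches!(b, b'0'..=b'9' | b'_')
}
```

Spelling out the byte ranges lets a reviewer compare the sets against the
source without knowing what a library helper accepts.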

**The BUG rule:** when the source's behavior is itself defective (malformed
output, crash), reproduce it bug-for-bug and mark the site `BUG(port):` with a
repro. Behavior matching (Step 6) asserts the defective output; fixes ship
only in a flagged post-parity change. The port's job is fidelity; improvement
is a separate, reviewable commit.
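
A minimal sketch of a preserved defect, assuming a made-up source quoting
routine that escapes double quotes but forgets backslashes. `quote` is a
hypothetical name.

```rust
/// Hypothetical port of a defective quoting routine.
pub fn quote(s: &str) -> String {
    let mut out = String::from("\"");
    for c in s.chars() {
        // BUG(port): the source escapes `"` but not `\`, so output can be malformed.
        // Repro: input a\ yields "a\" and the closing quote reads as escaped.
        if c == '"' {
            out.push('\\');
        }
        out.push(c);
    }
    out.push('"');
    out
}
```

The parity test for this site would assert the malformed output from the
repro, so an implementer who "fixes" it in passing fails the match.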

**The error-recovery rule:** allocation-failure returns and structural-error
returns often share one sentinel in the source (NULL, None, -1). They must
not share one target construct: an allocation failure aborts the operation;
a structural error records the error and returns whatever partial result the
source returned. Every guard row in the inventory records which kind it is —
`allocation-guard` or `precondition-guard` (see `templates/inventory.tsv`).
Run 2 collapsed the two and got wrong error positions; the rule sweep that
followed fixed three more sites no test covered.
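
One way to keep the two guard kinds apart in a Rust target, sketched on a
hypothetical comma-separated integer parser. It assumes the source returns the
items parsed so far plus the byte offset of the bad field.

```rust
use std::collections::TryReserveError;

/// Hypothetical result: the items parsed so far plus any structural error.
#[derive(Debug, PartialEq)]
pub struct Parsed {
    pub items: Vec<i64>,
    pub error_at: Option<usize>,
}

pub fn parse_list(input: &str) -> Result<Parsed, TryReserveError> {
    let mut items = Vec::new();
    let mut offset = 0;
    for field in input.split(',') {
        let value = match field.parse::<i64>() {
            Ok(value) => value,
            // precondition-guard: record the position, return the partial result.
            Err(_) => return Ok(Parsed { items, error_at: Some(offset) }),
        };
        // allocation-guard: abort the whole operation.
        items.try_reserve(1)?;
        items.push(value);
        // Advance past this field and its comma.
        offset += field.len() + 1;
    }
    Ok(Parsed { items, error_at: None })
}
```

For `"1,22,x,4"` this returns the items `[1, 22]` with `error_at` set to 5.
Routing both guards through `Err` would drop the partial result.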

**The UNKNOWN rule:** when neither this table nor the inventory decides a
case, translate to the most conservative representation the target offers,
mark it `TODO(port):` with the open question, and keep moving. UNKNOWN is an
answer; a stalled batch is not.
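
A sketch of a conservative representation, assuming a source struct whose
string pointer has undecided nullability and lifetime. `Node` and its fields
are hypothetical, and Rust stands in for the target.

```rust
/// Hypothetical port of a source struct holding a raw string pointer.
#[derive(Debug, Clone, PartialEq)]
pub struct Node {
    pub id: u32,
    // TODO(port): can `label` be NULL, and can a Node outlive the input buffer?
    pub label: Option<String>,
}

impl Node {
    /// Copies the label, so the node does not borrow from the input buffer.
    pub fn new(id: u32, label: Option<&str>) -> Self {
        Node { id, label: label.map(str::to_owned) }
    }
}
```

An owned, optional field holds up under either answer to both questions, and a
later step can narrow it once the inventory has a row for the site.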

## 3. The sanctioned escape hatch

Translations that can't be expressed safely get exactly one pressure valve,
used visibly:

- [e.g., `unsafe` is allowed where the source was already unsafe — never to
  silence the borrow checker on safe logic.]
- Every use carries a justification comment: `// SAFETY: <why this is sound>`.
- Every deferred decision carries a greppable marker: `TODO(port):`,
  `PERF(port):`, `BUG(port):` (plus `SAFETY:` on every escape-hatch use).
  These markers are the queue for later steps — the format is load-bearing,
  do not vary it.
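
A minimal sketch of a sanctioned use, assuming the source already handled a
raw C string pointer at this site. `name_len` is a hypothetical name.

```rust
use std::ffi::CStr;
use std::os::raw::c_char;

/// Hypothetical port of a source function that measures a C string.
///
/// # Safety
/// `ptr` must be null or point to a NUL-terminated string that stays valid
/// and unmodified for the duration of the call.
pub unsafe fn name_len(ptr: *const c_char) -> Option<usize> {
    if ptr.is_null() {
        return None;
    }
    // SAFETY: `ptr` is non-null (checked above) and the caller guarantees a
    // valid NUL-terminated string.
    let name = unsafe { CStr::from_ptr(ptr) };
    // Length in bytes, excluding the terminating NUL.
    Some(name.to_bytes().len())
}
```

The `unsafe` block wraps only the pointer read, so the justification covers
exactly one operation.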

## 4. Naming and output paths

A file counts as done when its output file exists on disk, so these rules are
what make the whole run resumable. They are not style preferences.

- Source `[path pattern]` → target `[path pattern]`. One source file, one
  target file, no exceptions without a rule here.
- [Module/package naming rule.]
- [Test file naming rule.]
- [Import specifier convention for the target's module system.] For example,
  TS `nodenext` expects `./mod.js` specifiers for `.ts` files in ESM imports.
  Decide once, or every implementer rediscovers it.
- [Home module for every shared type and helper the translations import.]
  Name the canonical owner of the value union, type-dispatch helpers, and repr
  emulation. An unassigned shared type becomes N incompatible local copies.
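
The path rule and the resume check can be sketched as follows. The
`src/**/*.c` → `port/**/*.rs` pattern and both function names are assumptions
for illustration; substitute your own patterns.

```rust
use std::path::{Path, PathBuf};

/// Hypothetical rule: src/<rel>.c maps to port/<rel>.rs; anything else is unmapped.
pub fn target_path(source: &Path) -> Option<PathBuf> {
    if source.extension()? != "c" {
        return None;
    }
    let rel = source.strip_prefix("src").ok()?;
    Some(Path::new("port").join(rel).with_extension("rs"))
}

/// Sources still to translate: the target is missing, or no rule maps them.
pub fn pending(sources: &[PathBuf]) -> Vec<PathBuf> {
    sources
        .iter()
        .filter(|source| !target_path(source).map_or(false, |target| target.exists()))
        .cloned()
        .collect()
}
```

The extension check keeps the mapping one-to-one: without it, `scan.c` and
`scan.h` would share a target and one would look done before it was started.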

## 5. The gap inventory

Decisions about [your gap — lifetimes, ownership, nullability] are **not made
by implementers**. They are looked up: `migration/inventory.tsv`, one row per
site. If your site isn't in the inventory, that's an inventory bug — flag it,
apply the UNKNOWN rule, keep moving.
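
A minimal sketch of the lookup. Each row holds file, symbol, source construct,
classification, the answer (target translation), the evidence, and the status;
`templates/inventory.tsv` defines the columns. `decision_for` is a hypothetical name.

```rust
/// Hypothetical lookup. Columns: file, symbol, source construct,
/// classification, answer, evidence, status, tab-separated.
pub fn decision_for<'a>(tsv: &'a str, file: &str, symbol: &str) -> Option<&'a str> {
    // Return the answer from the first row matching file and symbol.
    tsv.lines().find_map(|line| {
        let mut columns = line.split('\t');
        if columns.next()? == file && columns.next()? == symbol {
            columns.nth(2)
        } else {
            None
        }
    })
}
```

A `None` result is the inventory-bug case; the function supplies no default
for an implementer to lean on.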

## 6. Per-file obligations

Every translated file ends with a status trailer:

```
// PORT STATUS: confidence=[high|medium|low] todos=[N]
```

Reviewers check the trailer against the file's actual `TODO(port)` count —
a trailer that undercounts is a finding.
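
The reviewer's check is mechanical enough to sketch. This assumes the
filled-in trailer drops the placeholder brackets (e.g., `todos=2`) and sits on
the last non-blank line. `todo_counts` is a hypothetical name.

```rust
/// Hypothetical check. Returns (declared, actual) TODO counts, or None when
/// the trailer is missing or has no parseable `todos=` field.
pub fn todo_counts(file: &str) -> Option<(usize, usize)> {
    // Assumption: the trailer is the last non-blank line of the file.
    let last = file.lines().rev().find(|line| !line.trim().is_empty())?;
    let fields = last.trim().strip_prefix("// PORT STATUS: ")?;
    let declared: usize = fields
        .split_whitespace()
        .find_map(|field| field.strip_prefix("todos="))?
        .parse()
        .ok()?;
    // Count exact marker occurrences anywhere in the file.
    let actual = file.matches("TODO(port):").count();
    Some((declared, actual))
}
```

A declared count below the actual count is the undercount finding. The match
is literal, so a marker written in any other format would go uncounted.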

## 7. Deviation log

Every departure from the documented process gets one line here: skipped
passes, waived checks, untriggered defaults. Each line records an ID in
`DEV-001` style, the date, what was skipped or waived, and who sanctioned it.
Entries are written at gates, by the human or with the human's sign-off. A
deviation nobody logged is a deviation nobody approved; Run 1's skipped review
pass is the model entry.

| ID | Date | Deviation | Sanctioned by |
|---|---|---|---|
| DEV-001 | [date] | [e.g., Step 3 per-file review pass skipped — budget] | [who] |
