# Why each deny rule exists

`settings.json` goes in `.claude/settings.json` of the repo being migrated. The
human installs it **before prompt 03** (Step 2's pilot needs the denies live),
and it stays active **through Step 4** (prompt 05). The test denies are
**re-activated for Step 6's fix loops** (fixers read failure evidence; only
the build daemon re-runs tests).

The install is a copy, not a suggestion:
`cp templates/settings.json <target repo>/.claude/settings.json`. Prompts 03
and 04 verify the file exists and refuse to fan out without it, because in
Run 2 the install was silently skipped and the deny rules were inactive for the
entire run.

These are the process's in-loop bans, enforced by configuration rather than by
asking nicely. Remove or adjust them for the phases where the human (or the
build daemon) needs the commands back. The deny list is a template: substitute
your target's build/test commands. The rules are guardrails against accidental
invocation inside loops, not a security boundary; a determined wrapper script
can bypass pattern matching.
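
A minimal sketch of the install and the pre-fan-out check, for anyone who wants
them scripted. The helper names `install_settings` and `require_settings` are
hypothetical.

```shell
# Hypothetical helper: copy the template into the repo being migrated.
install_settings() {
  template=$1
  repo=$2
  mkdir -p "$repo/.claude" && cp "$template" "$repo/.claude/settings.json"
}

# Hypothetical helper: return non-zero if the fan-out should be refused.
require_settings() {
  file="$1/.claude/settings.json"
  if [ ! -f "$file" ]; then
    echo "refusing to fan out: $file is missing" >&2
    return 1
  fi
  return 0
}
```

The `mkdir -p` matters on a fresh repo: a bare `cp` fails when `.claude/` does
not exist yet.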

## The git rules

One agent running `git reset` or `git checkout` in a shared worktree destroys
the in-flight work of every other agent there: with sixteen agents sharing a
worktree, one reset wipes out the work of fifteen. Mutating git
commands are denied; read-only ones (`status`, `diff`, `log`) stay allowed
because reviewers use them as evidence. `git clean` is denied with special
prejudice: translated outputs are untracked files until the batch commit, so
it is the single most destructive command for a fan-out. Commits happen at
batch boundaries, by the orchestrating session, not by loop agents.
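
A sketch of how that split might look, covering only the commands named in this
section. It assumes the `permissions.allow` / `permissions.deny` layout and the
`Bash(<prefix>:*)` pattern form; `git_rules` is a hypothetical name, and
`templates/settings.json` remains the real list.

```shell
# Hypothetical helper: print an illustrative git-only permissions fragment.
# Assumption: Bash(<prefix>:*) matches commands starting with <prefix>.
git_rules() {
  cat <<'EOF'
{
  "permissions": {
    "allow": [
      "Bash(git status:*)",
      "Bash(git diff:*)",
      "Bash(git log:*)"
    ],
    "deny": [
      "Bash(git reset:*)",
      "Bash(git checkout:*)",
      "Bash(git clean:*)"
    ]
  }
}
EOF
}

git_rules
```

Prefix patterns match the command text, so a variant such as
`git -C <dir> reset` may slip past them.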

## The compiler rules

The compiler is banned inside the translation loop for two reasons. The cheap
reason: an expensive build run by 64 agents independently turns the machine
into a space heater. The important reason: Step 3's contract is "drafts don't
need to compile," and an agent that *can* compile will start optimizing for
the compiler instead of the rulebook, playing it safe and translating less. The
compiler gets its turn in Step 4, run once per round by a single survey-build
script, and its error list arrives as a machine queue.
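
A rough sketch of that shape, not the kit's actual script: run the build once
and reduce its output to a queue file, a TSV of file, module, error code,
message as in prompt 05. The name `survey_build` is hypothetical and the
`file:line:col: error: message` diagnostic format is GCC/Clang style; adapt the
pattern to your compiler. Prompt 05 also slices the queue by module and orders
it leaves-to-root per the dependency map, which this sketch leaves out.

```shell
# Hypothetical helper. Usage: survey_build <queue file> <build command...>
survey_build() {
  queue=$1
  shift
  tab=$(printf '\t')
  # A failing build is the expected case, so its exit status is ignored.
  # Matches errors that look like "file:line:col: error: message".
  # Each one becomes "file<TAB>module<TAB>error code<TAB>message"; here the
  # file's directory stands in for the module and "-" for the error code,
  # which this format doesn't carry. sort -u drops duplicates.
  { "$@" 2>&1 || true; } |
    sed -n "s|^\(\(\([^:]*\)/\)\{0,1\}[^:/]*\):[0-9][0-9]*:[0-9][0-9]*: error: \(.*\)|\1${tab}\3${tab}-${tab}\4|p" |
    sort -u > "$queue"
}
```

For example, `survey_build errors.tsv make -k` keeps building past the first
failure, so one round collects as many errors as possible.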

If your target's typecheck is cheap (`tsc`, `go vet`), delete those rules and
run the typechecker inside the loop. As the README puts it, every referee has a
price, and the price decides its position.
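
One way to sketch that adjustment is to generate the deny list from the
commands you still want banned and leave the cheap check out. The helper
`render_denies`, the `Bash(<prefix>:*)` pattern form, and the Go target are
assumptions for illustration.

```shell
# Hypothetical helper: print a deny list with one pattern per argument.
# Arguments are not JSON-escaped, so keep quotes and backslashes out of them.
render_denies() {
  sep=''
  printf '{"permissions": {"deny": ['
  for cmd in "$@"; do
    printf '%s"Bash(%s:*)"' "$sep" "$cmd"
    sep=', '
  done
  printf ']}}\n'
}

# Assumed Go target: build and test stay banned, `go vet` is left out.
render_denies "go build" "go test"
```

Leaving a command off the deny list only stops blocking it; unattended loop
agents may also need a matching allow entry.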

## The test rules

Same logic as the compiler, applied to Step 6: fixers work read-only from
failure evidence; only the build daemon re-runs tests. Long test commands run
by parallel agents also exhaust sockets, disk, and process limits, so a heavy
suite may need OS-level resource isolation (e.g., cgroups) on top of these
denies.
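
A minimal sketch of cgroup isolation for the daemon's test runs, assuming a
Linux host with a systemd user session that has these controllers delegated.
The name `run_isolated`, the `RUNNER` override, and all three limit values are
placeholders.

```shell
# Hypothetical helper: run a command in a transient systemd scope (a cgroup).
# RUNNER is a hypothetical override; RUNNER=echo prints the arguments instead.
run_isolated() {
  # Placeholder limits: 8 GiB of memory, 512 tasks, four CPUs' worth of time.
  "${RUNNER:-systemd-run}" --user --scope --quiet \
    -p MemoryMax=8G -p TasksMax=512 -p CPUQuota=400% \
    -- "$@"
}
```

For example, `run_isolated make test`. These properties cap memory, tasks, and
CPU; sockets and disk space need separate limits.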

## What's deliberately NOT here

There is no deny rule for editing the rulebook, because permission rules can't
express "read-only for loop agents, writable for the human." That rule is
enforced by prompt contract (every kit prompt queues amendments instead of
applying them) and by review: a diff touching `RULEBOOK.md` inside a batch is
an automatic finding.
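
The review half of that is mechanical enough to sketch. The helper
`flag_rulebook_edits` and its `FINDING:` output format are hypothetical; it
assumes a list of changed paths on stdin, one per line.

```shell
# Hypothetical helper: read changed paths on stdin and return non-zero if any
# of them is a RULEBOOK.md, at the repo root or in a subdirectory.
flag_rulebook_edits() {
  hits=$(grep -E '(^|/)RULEBOOK\.md$' || true)
  if [ -z "$hits" ]; then
    return 0
  fi
  # Assumed output format: one finding line per offending path.
  printf '%s\n' "$hits" | sed 's/^/FINDING: batch diff touches /'
  return 1
}
```

Before the batch commit, `git diff --name-only HEAD | flag_rulebook_edits`
checks tracked files using only a read-only git command.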
